# Changelog

## [0.5.1](https://github.com/anthropics/terraform-provider-anthropic/compare/v0.5.0...v0.5.1) (2026-12-22)

### Bug Fixes

* **client:** return every item from list data sources

  List data sources used to stop at 1,000 items with no warning. If a list has more items than that, a `for_each` or `count` over it now plans resources for the rest, so review your next plan and import any that already exist. Reading a very long list is slow, and the read fails above 256 MB. Set `max_items` to keep a limit.
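
  A minimal sketch of keeping the old limit, assuming `max_items` is set on the data source itself. The names `all` and `workspace_count` are hypothetical.

  ```hcl
  # Assumption: max_items is an argument of the list data source.
  data "anthropic_workspaces" "all" {
    max_items = 1000 # the limit that used to apply silently
  }

  # Hypothetical output: shows how many items a for_each or count would see.
  output "workspace_count" {
    value = length(data.anthropic_workspaces.all.items)
  }
  ```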


### Chores

* bump go sdk to v2.27.0
* **docs:** explain compliance state, telemetry content and scope, and schedules with no budget
* **docs:** say what removing an argument with a default does


### Documentation

* **api:** describe who can set Workspace `safeguards_storage` to `none`
* use Claude Opus 5.6 and Sonnet 5.6 in examples

## [0.5.0](https://github.com/anthropics/terraform-provider-anthropic/compare/v0.4.0...v0.5.0) (2026-12-21)

### Features

* **api:** remove the endpoint that deletes Admin API keys


### Bug Fixes

* **provider:** keep the beta a resource needs on Google Cloud when the provider block sets `betas`

  With `betas` set only in the provider block, a read such as `data.anthropic_beta_agents` failed on Google Cloud with a 404.

  On Google Cloud the provider block's `betas` are now sent together with each request's own beta, as they are on the Claude API. Until now they replaced it. As a result, combinations of values that the API refuses now fail on Google Cloud too. For example, the memory resources and data sources (`anthropic_beta_memory_store`, `anthropic_beta_memory_stores`, `anthropic_beta_memory`, `anthropic_beta_memories`) get a 400 when the block has `managed-agents-2026-04-01`. Take such a value out of the block.
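
  A minimal sketch of that edit. Credentials are left out.

  ```hcl
  provider "anthropic" {
    platform             = "google_cloud"
    google_cloud_project = "my-project"
    workspace_id         = "wrkspc_01..."

    # Removed: this value is now sent with the memory types' own beta,
    # and the API answers that combination with a 400.
    # betas = ["managed-agents-2026-04-01"]
  }
  ```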


### Chores

* bump go sdk to v2.26.0

## [0.4.0](https://github.com/anthropics/terraform-provider-anthropic/compare/v0.3.0...v0.4.0) (2026-12-18)

### Features

* **api:** add `none` to Workspace `safeguards_storage` for zero data retention
* manage workspaces and telemetry destinations on Google Cloud

  `anthropic_workspace`, `anthropic_beta_workspace`, `anthropic_telemetry_destination`, `anthropic_beta_telemetry_destination` and their data sources now work with `platform = "google_cloud"`.

* move skills, RBAC groups and RBAC group members out of beta with a `moved` block

  `anthropic_beta_skill`, `anthropic_beta_rbac_group` and `anthropic_beta_rbac_group_member` can now switch to the type without `beta_` and keep the resource. Change the type in the block and its references, remove `betas` from a skill, and add a `moved` block from the old address to the new one. This needs Terraform 1.8 or later. Apply the move before any other change: until then, a plan that changes or destroys the resource shows values that the configuration marks as sensitive. A resource with such a value plans an update that changes nothing. The beta types stay available.

* **provider:** warn about easy-to-miss changes in a plan

  Plans now warn when a change:

  - Turns off the Compliance API
  - Exports prompts and responses from all workspaces
  - May send prompts and responses to a new host
  - Makes a telemetry destination cover every AWS Region
  - Clears `enabled` on a Claude Tag channel or workspace
  - Leaves a scheduled deployment with no budget

  These are warnings only, so runs that passed before still pass.
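
A minimal sketch of moving a skill out of beta, as the `moved` entry above describes. The name `reviewer` is hypothetical, and the skill's own arguments are left out.

```hcl
terraform {
  # Moving a resource to another type needs Terraform 1.8 or later.
  required_version = ">= 1.8"
}

# Hypothetical name. Was: resource "anthropic_beta_skill" "reviewer"
resource "anthropic_skill" "reviewer" {
  # Keep the existing arguments here, and remove betas.
}

# Keeps the existing skill instead of destroying it and creating another.
moved {
  from = anthropic_beta_skill.reviewer
  to   = anthropic_skill.reviewer
}
```

The same shape should work for RBAC groups and RBAC group members, with their own type names.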


### Bug Fixes

* fail the plan on a private key in a tunnel certificate

  `anthropic_beta_tunnel_certificate` now fails the plan when `ca_certificate_pem` contains a private key, which the API refuses. Before, the apply sent the key, printed it at `TF_LOG=DEBUG` and could archive the working certificate first. A value that is unknown until apply is checked during the apply: the key still isn't sent, but only `create_before_destroy` keeps the working certificate. While the configuration holds a key, `terraform destroy` stops too: remove the key or add `-refresh=false`.
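
  A minimal sketch of a certificate set up with this in mind. The name `ca` and the file `ca-cert.pem` are hypothetical, and the resource's other arguments are left out.

  ```hcl
  resource "anthropic_beta_tunnel_certificate" "ca" {
    # Hypothetical file. It should hold certificates only, no private key.
    ca_certificate_pem = file("${path.module}/ca-cert.pem")

    # Other arguments left out.

    lifecycle {
      # Matters if the value above ever becomes unknown until apply:
      # the working certificate then survives a check that fails at apply.
      create_before_destroy = true
    }
  }
  ```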


### Chores

* bump go sdk to v2.25.0
* **internal:** remove unreleased code


### Documentation

* **api:** say that attaching safeguards storage turns retention on with zero data retention
* lead the quick start with federation and `ant auth login`

## [0.3.0](https://github.com/anthropics/terraform-provider-anthropic/compare/v0.2.0...v0.3.0) (2026-12-16)

### ⚠ BREAKING CHANGES

* **api:** remove deprecated fields from beta telemetry destinations

  The beta telemetry destinations resource no longer sends a beta value by default and has the same fields as the generally available API.

  Read `last_error`, `last_error_at` and `last_success_at` under `delivery_health.traces` instead of directly under `delivery_health`. The API's response to a delete has `telemetry_destination_id` instead of `id`.
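
  A minimal sketch of the change to an expression, assuming `delivery_health` and `traces` are single objects rather than lists. The resource name `main` and the output name are hypothetical.

  ```hcl
  # Hypothetical output over a destination named "main".
  # Assumption: delivery_health and traces are objects, so no index is needed.
  output "telemetry_last_error" {
    # Before: anthropic_beta_telemetry_destination.main.delivery_health.last_error
    value = anthropic_beta_telemetry_destination.main.delivery_health.traces.last_error
  }
  ```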

### Features

* **api:** add `anthropic_telemetry_destination` and its data sources

  To switch from `anthropic_beta_telemetry_destination` and keep the destination, change the type in the block and its references, remove `betas`, and add a `moved` block from the old address to the new one. The move needs Terraform 1.8 or later. Without the `moved` block, Terraform plans to destroy the destination and create another. The beta type stays available.

* **api:** remove deprecated fields from beta telemetry destinations
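
A minimal sketch of the switch to `anthropic_telemetry_destination`. The name `main` is hypothetical, and the destination's own arguments are left out.

```hcl
# Hypothetical name. Was: resource "anthropic_beta_telemetry_destination" "main"
resource "anthropic_telemetry_destination" "main" {
  # Keep the existing arguments here, and remove betas.
}

# Without this block, the plan destroys the destination and creates another.
moved {
  from = anthropic_beta_telemetry_destination.main
  to   = anthropic_telemetry_destination.main
}

# References change type too.
```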


### Bug Fixes

* **provider:** send the provider's betas when signed in with a saved login or workload identity federation


### Chores

* bump go sdk to v2.23.0
* bump go sdk to v2.24.0
* **docs:** use us-east-1 in the External Storage region examples

## [0.2.0](https://github.com/anthropics/terraform-provider-anthropic/compare/v0.1.0...v0.2.0) (2026-12-15)

### ⚠ BREAKING CHANGES

* write settings that were strings, such as `effort = "high"`, as objects

  `effort = "high"` is now `effort = { high = {} }`, and `permission_policy = "always_ask"` is now `permission_policy = { always_ask = {} }`. The name inside the braces is the old value, in lower case.

  To upgrade from 0.1.0:

  1. **Edit your configuration.** Until you do, `validate` and `plan` say "object required, but have string".
  2. **Edit expressions and outputs that read one of these values.** `model.effort == "high"` becomes `model.effort.high != null`. An output that exposes one of these values changes type, and configurations that read it through `terraform_remote_state` will see the new type.
  3. **Read the first plan before you apply it.** A comparison with a string that you haven't edited gives no error from `validate` or `plan`. `model.effort == "high"` is now always `false`, and `model.effort != "low"` is always `true`. So `count = model.effort == "high" ? 1 : 0` plans to destroy the resource it is on.

  State needs no action: the provider upgrades state from 0.1.0 by itself.

  The settings that change:

  - `anthropic_beta_agent` and `anthropic_beta_bedrock_agent`: `model.effort`, every `permission_policy`, and `user_input` under `web_fetch.url_sources`. On `anthropic_beta_agent`, also `inline_agents` under `multiagent`.
  - `anthropic_beta_claude_tag_slack_channel` and `anthropic_beta_claude_tag_slack_workspace`: `settings.guest_policy` and `settings.reply_mode`.
  - `anthropic_compliance_settings`: `state`.
  - Read-only, so only expressions that read them change: `paused_reason.error.error` on `anthropic_beta_deployment`, `state.disabled.reason` on `anthropic_beta_telemetry_destination`, and `attachment` on `anthropic_external_key`.
  - Data sources: the same attributes, on the data sources that have them. Also `source` on `anthropic_rbac_role`, `anthropic_rbac_roles`, `anthropic_beta_rbac_role` and `anthropic_beta_rbac_roles`, `limits.source` on `anthropic_workspace_rate_limits`, `workspaces` on `anthropic_beta_telemetry_destination` and `anthropic_beta_telemetry_destinations`, and `auth.mcp_oauth.refresh.token_endpoint_auth` on `anthropic_beta_vault_credential` and `anthropic_beta_vault_credentials`.

  What else to expect:

  - `terraform state show` shows nothing for a resource from 0.1.0 until the first `apply` or `apply -refresh-only` with this version, and `terraform show` fails until then.
  - There is no way back to 0.1.0 after that apply. Keep a copy of the state file if you may need one.
  - Leave `-refresh=false` off the first `apply` after the upgrade. State from 0.1.0 doesn't hold the attributes that are new in this version, so with the flag set, that apply can end with "Provider produced inconsistent result after apply". The change still goes through, and the next plan is clean.

* mark the `url` of an organization webhook as sensitive

  The `url` of `anthropic_beta_organization_webhook`, and of its two data sources, can carry a credential, so plans now show it as `(sensitive value)`. A root module output that passes it on fails with "Output refers to sensitive values" until you add `sensitive = true` to the output.

* plan the default permission policy of a toolset that sets none

  On `anthropic_beta_agent`, a `permission_policy` that the configuration leaves out of a toolset now means the default. That is `always_allow` for `agent_toolset_20260401` and `always_ask` for `mcp_toolset`. A tool that the configuration lists in `configs` takes the policy of its toolset's `default_config`. Before, a deleted line stayed in force, and a later edit to `tools` reset the policy without the plan saying so. If the configuration leaves `configs` out, nothing changes for the tools it holds.

  After you upgrade, an agent plans one update if a policy differs from the default where the configuration writes none: in a `default_config`, or on a tool that it lists in `configs`. For `agent_toolset_20260401` that update loosens the policy to `always_allow`, so read the plan. To keep a policy, do one of two things before you upgrade: write it in the configuration, or list the `default_config` or `configs` that holds it in `ignore_changes`.
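
A minimal sketch of a configuration after these three breaking changes. The resource and output names are hypothetical, other arguments are left out, and the nesting of `model` and `tools` is an assumption, so check it against the resource's page.

```hcl
# Hypothetical agent. Other arguments are left out.
resource "anthropic_beta_agent" "reviewer" {
  model = {
    effort = { high = {} } # was: effort = "high"
  }

  # Assumption: tools is a list of objects keyed by toolset name.
  tools = [{
    agent_toolset_20260401 = {
      default_config = {
        # Written out, so it doesn't loosen to the always_allow default.
        permission_policy = { always_ask = {} }
      }
    }
  }]
}

# Stand-in for any resource whose count reads the setting.
resource "terraform_data" "high_effort_only" {
  # Was: model.effort == "high", which is now always false.
  count = anthropic_beta_agent.reviewer.model.effort.high != null ? 1 : 0
}

# Hypothetical output over a webhook named "audit".
output "webhook_url" {
  value     = anthropic_beta_organization_webhook.audit.url
  sensitive = true # required in a root module now that url is sensitive
}
```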

### Features

* add `anthropic_beta_external_storage` and `anthropic_beta_workspace`

  `anthropic_beta_external_storage` is a storage bucket in your own cloud account that Anthropic writes inference data to. `anthropic_beta_workspace` attaches it to a workspace, with `inference_data_privacy`. Each type has a data source for one object and one for a list.

  Anthropic has to enable External Storage for your organization first. Creating the storage also activates it, so set up the bucket and Anthropic's access to it before you create the resource.

  To set or read `inference_data_privacy`, list `efs-2026-10-01` in `betas`, on the resource or data source or in the provider block. Without it, the API refuses a write with "'inference_data_privacy' is not a valid field.", and a read leaves the block out. If you add it to the resource's `betas` later, that plan shows `inference_data_privacy` as known after apply, and the apply reads it. An Admin API key can't set `inference_data_privacy`: use an API key that belongs to a user or a service account, or an OAuth token.

  `anthropic_beta_workspace` manages the same workspaces as `anthropic_workspace`, so manage each workspace with one of the two types. Its page says how to move a workspace over.

* add `async_tools` to `anthropic_beta_deployment`

  With `async_tools = { enabled = {} }`, the agent can keep working and respond to messages while its tool calls run. A new deployment defaults to `{ disabled = {} }`. Removing the attribute keeps the current value, so write `{ disabled = {} }` to turn async tools off.

  The API refuses `enabled` if a model that the agent can use doesn't support async tools. The `anthropic_models` data source shows which models do, as `capabilities.async_tools.supported` on each item.

* add `permission_policy` to the custom tools of an agent

  A custom tool on `anthropic_beta_agent` or `anthropic_beta_bedrock_agent` now takes a `permission_policy`, like the toolsets: `{ always_allow = {} }`, `{ always_ask = {} }` or `{ auto = {} }`.

  - **On `anthropic_beta_agent`, a custom tool with no `permission_policy` gets `{ always_allow = {} }`.** Terraform plans, sends and saves that value, and the plan shows it. If you set a custom tool's policy outside Terraform, write it in the configuration or list it under `ignore_changes`. Otherwise the next plan shows it going back to `always_allow`.
  - **On `anthropic_beta_bedrock_agent`, the service fills in a policy that you leave out.** If you edit or move such a tool, a policy set outside Terraform is lost, and the plan only says "(known after apply)".
  - **If you stay on 0.1.0,** updating an agent resets a custom tool's policy that was set outside Terraform to `always_allow`, even when the update doesn't touch the tool. The plan doesn't show it.

* **api:** add `delivery_health.traces` to beta telemetry destinations

  `anthropic_beta_telemetry_destination` and its two data sources now have a read-only `delivery_health.traces`, which holds `last_error`, `last_error_at` and `last_success_at`. The three attributes of the same names directly under `delivery_health` are deprecated: read them under `delivery_health.traces` instead. They still hold their values.

* **api:** add IAM user and root user caller types for Amazon Bedrock
* **api:** report automatic approvals of spend-limit increases
* filter the `anthropic_workspaces` data source by `user_profile_ids`

  The data source then returns only the workspaces that have one of these user profiles attached. It takes at most 10 IDs.

* **provider:** refuse a resource that belongs to another organization

  If you change `organization_id` and the credentials to another organization, `plan`, `apply` and `destroy` now stop with "Resource belongs to another organization", and state stays as it was. Before, Terraform dropped organization-level resources such as workspaces from state and created them again in the new organization. To go on, use the first organization's credentials and `organization_id` again, or run `terraform state rm` and then create or import the resource in the new organization.

  The provider can't check this in three cases: when `organization_id` is `unchecked`, for RBAC groups and their members, and for a resource that an earlier version created and nothing has updated since.

* write settings that were strings, such as `effort = "high"`, as objects
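
A minimal sketch of three of these features: `async_tools`, the `user_profile_ids` filter, and the beta value that `inference_data_privacy` needs. All names are hypothetical, other arguments are left out, and the `id` attribute on each model is an assumption.

```hcl
data "anthropic_models" "all" {}

# Hypothetical output: the models that support async tools.
# Assumption: each item exports id.
output "async_tool_models" {
  value = [
    for m in data.anthropic_models.all.items : m.id
    # try() covers a missing capability, and == true covers a null value.
    if try(m.capabilities.async_tools.supported, false) == true
  ]
}

# Hypothetical deployment. Other arguments are left out.
resource "anthropic_beta_deployment" "nightly" {
  # Write { disabled = {} } to turn this off. Deleting the line keeps it on.
  async_tools = { enabled = {} }
}

# Hypothetical input for the workspace filter.
variable "user_profile_ids" {
  type = list(string)

  validation {
    condition     = length(var.user_profile_ids) <= 10
    error_message = "The filter takes at most 10 IDs."
  }
}

# Only the workspaces that have one of these user profiles attached.
data "anthropic_workspaces" "by_profile" {
  user_profile_ids = var.user_profile_ids
}

# Hypothetical workspace. Other arguments are left out.
resource "anthropic_beta_workspace" "private" {
  # Needed to set or read inference_data_privacy.
  betas = ["efs-2026-10-01"]
}
```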


### Bug Fixes

* don't lose the object when a resource is renamed or replaced

  Renaming one of these resources without a `moved` block, or replacing it under `create_before_destroy`, could delete the object while the apply reported success: `anthropic_beta_spend_limit`, `anthropic_workspace_service_account`, `anthropic_federation_rule_workspace`, `anthropic_beta_claude_tag_bundle_target` and `anthropic_beta_claude_tag_slack_channel`. The object now exists when the apply ends. Under `create_before_destroy` it is the same object. After a rename it can be a new object with a new ID, so use a `moved` block to keep the old one.

* don't retry a tunnel or webhook create that may have worked

  Creating an `anthropic_beta_tunnel` or `anthropic_beta_organization_webhook` is now retried only after a 429 or when no connection could be made. After a server error, or when the connection times out or drops before the whole response arrives, the apply fails and warns "The resource may have been created". In those cases 0.1.0 sent the create again without a warning and could leave a second tunnel or webhook. Look for the object, and import or delete it, before you apply again.

* fail the plan on spend limit and bundle target values that go wrong at apply

  `anthropic_beta_spend_limit` now fails the plan on an `amount` that isn't a whole number of at most 19 digits, and on a `period` that isn't in lower case. `anthropic_beta_claude_tag_bundle_target` fails it on a `type` that isn't in lower case. The API refuses all of these values. A change of `period` or `type` replaces the resource, so the apply used to delete the old object and then fail to create the new one. An `amount` with leading zeros still works, and now gets a warning. While the configuration holds a refused value, `terraform destroy` stops too, even for a resource that was never created: correct the value or add `-refresh=false`.

* keep the rest of the credentials file when a saved login is refreshed

  With `profile` or `ANTHROPIC_PROFILE` set to a saved login, a token refresh used to rewrite that login's credentials file with only the fields the provider knew. `account_uuid` and fields that other tools had written were lost. A refresh now keeps them.

* **logging:** keep secrets out of `TF_LOG=TRACE` output

  At `TF_LOG=TRACE`, `TF_LOG=JSON` and `TF_LOG_PROVIDER=TRACE`, the log showed some attribute values in plain text, including a deployment's `authorization_token_wo`, a vault credential's `mcp_server_url` and `token_endpoint`, and an agent's MCP server URLs. The Terraform plugin framework printed them, and it no longer does.

  The framework's own TRACE lines are gone from the log, and `TF_LOG_SDK_FRAMEWORK=TRACE` does not bring them back. Its DEBUG lines and the provider's request and response logs are unchanged.

* manage a workspace's resources with an API key that isn't scoped to a workspace

  Set `workspace_id` in the provider block, and such a key manages that workspace's agents, skills and vaults as well as the organization-level resources it could already manage. Before, the run stopped with "Workspace check failed". Without `workspace_id`, the API still refuses each workspace-level resource with "This API key is not scoped to a workspace".

  The run stops at the start if the key can't use the workspace. An Admin API key still can't be combined with `workspace_id`. Nothing changes for other credentials.

* mark the `url` of an organization webhook as sensitive
* plan a federation rule's `workspace_id` again after its last workspace is removed

  When someone removed the last workspace of an `anthropic_federation_rule` outside Terraform, the plan said "No changes", and the next update of anything else on the rule quietly enabled it in `workspace_id` again. Now the plan adds `workspace_id`, as it already did when the rule had other workspaces left, and the apply enables the rule there again. With `ignore_changes = [workspace_id]`, the rule stays without a workspace.

* plan the default permission policy of a toolset that sets none
* **provider:** log the organization a run acts in instead of warning on every run

  The "Anthropic organization" warning no longer prints on every `plan` and `apply`, where it could bury other warnings. Its text, which names the organization, workspace or cloud account that the run acts in, now goes to the provider's debug log: run Terraform with `TF_LOG_PROVIDER=DEBUG` and look for "This run reads and changes". Its advice for an Admin API key, or a key that isn't scoped to a workspace, now also appears on the error of a resource that the key can't manage.

  Credentials for another organization, workspace or AWS account still stop the run. `organization_id = "unchecked"` still warns "Organization check disabled", and `aws_account_id = "unchecked"` now has a warning of its own, "AWS account check disabled".

* **provider:** trim `workspace_id` on Bedrock and warn about inputs the API refuses

  On Amazon Bedrock, whitespace around `workspace_id` is now dropped, as it already is on `aws`, and a value of only blanks means the default project. A plan now warns about a null value in `metadata` or `tags`, and about a memory `precondition` whose hash is missing or malformed. These are warnings only, so every run ends as it did before.

* publish no new version when an imported skill's files are unchanged

  The first apply after an import of `anthropic_skill` or `anthropic_beta_skill` used to publish the configured files as a new version, even when they were the files of the latest version. Agents that follow the latest version picked it up. The first plan still adds the `file` blocks, but now it leaves `latest_version_id` as it is, and the apply publishes nothing.

  To compare the files, the import downloads them. Not every organization or credential can do that: the import then warns "Skill files were not read", and the first apply publishes a version as before. So does the first apply of a skill that 0.1.0 imported.

* read every page in list data sources and `find_one_by`

  `anthropic_workspaces`, `anthropic_models`, `anthropic_organization_users` and `anthropic_beta_organization_webhooks` used to stop at an empty page, even when the API said that more results followed. They now read on, so `items` can be longer. Anything built from the list, such as a `for_each` or a `count`, can then change, and the plan shows it.

  `find_one_by` on `anthropic_organization_user` counts matches on later pages too. It can now fail with "More than one match for find_one_by", or find a match that it used to miss.

* record `workspace_id` when a federation rule with one workspace is imported

  An import of `anthropic_federation_rule` used to leave `workspace_id` empty. The first plan then added it and updated the rule, even when the configuration named the workspace the rule was already enabled in. The import now records the workspace of a rule that is enabled in exactly one and doesn't apply to all workspaces, so that plan is empty, and `terraform plan -generate-config-out` fills in `workspace_id`. A rule enabled in several workspaces is imported as before.

  Two things differ after such an import. A configuration that leaves `workspace_id` out plans one update, which takes it out of state and leaves the rule's workspaces as they are. A configuration that names another workspace moves the rule there: before, the rule stayed enabled in both. Nothing changes for a rule that is already in state.

* update an `mcp_oauth` vault credential after its token expires

  Once the `expires_at` of an `mcp_oauth` credential had passed, an update to its `anthropic_beta_vault_credential` failed at apply unless it also set a later `expires_at`. Even a new `display_name`, new `metadata` or a new token failed. The API refuses an `expires_at` in the past, and every update sent it. An update now sends `expires_at` only when it changes.

  A new `access_token_wo` with no new `expires_at` now applies, and the new token keeps the old expiry. So set `expires_at` whenever you change the token.
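
A minimal sketch of the settings that four of these fixes describe: `workspace_id` for a key with no workspace scope, a `moved` block for a rename, `ignore_changes` on a federation rule, and `expires_at` next to a new token. All names are hypothetical, and other arguments are left out.

```hcl
# Hypothetical inputs.
variable "workspace_id" {
  type = string
}

variable "mcp_access_token" {
  type      = string
  sensitive = true
}

variable "mcp_token_expires_at" {
  type = string
}

provider "anthropic" {
  # Lets a key that isn't scoped to a workspace manage this one.
  # Can't be combined with an Admin API key.
  workspace_id = var.workspace_id
}

# Hypothetical rename from "old" to "team". Arguments are left out.
resource "anthropic_beta_spend_limit" "team" {}

# Keeps the same object and ID across the rename.
moved {
  from = anthropic_beta_spend_limit.old
  to   = anthropic_beta_spend_limit.team
}

# Hypothetical rule. Other arguments are left out.
resource "anthropic_federation_rule" "ci" {
  workspace_id = var.workspace_id

  lifecycle {
    # If its last workspace is removed outside Terraform, leave it that way.
    ignore_changes = [workspace_id]
  }
}

# Hypothetical credential. Other arguments are left out.
resource "anthropic_beta_vault_credential" "mcp" {
  auth = {
    mcp_oauth = {
      access_token_wo = var.mcp_access_token
      # Change this number whenever access_token_wo changes, so the new token is sent.
      access_token_wo_version = 1
      # Change this with the token, or the new token keeps the old expiry.
      expires_at = var.mcp_token_expires_at
    }
  }
}
```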


### Chores

* **api:** deprecate three `delivery_health` fields on telemetry destinations
* bump go sdk to v2.20.0
* bump go sdk to v2.21.0
* bump go sdk to v2.22.0
* **deps:** bump gRPC, go-plugin and other Go modules
* **docs:** update field descriptions for Amazon Bedrock
* **docs:** update the External Storage and beta workspace pages
* **internal:** run the breaking change check on a larger machine
* **internal:** set up releases
* **internal:** speed up CI
* **internal:** update code owners
* **internal:** use newer TLS settings in CI


### Build System

* **deps:** bump `golang.org/x/oauth2` to 0.38.0 and `go.yaml.in/yaml/v3` to 3.0.6

  Neither bump changes how the provider behaves. Dependencies used only by its tests and CI are bumped too.

* **deps:** bump `terraform-plugin-testing` to 1.16.0

  Only the provider's own tests use this module. It is not part of the released provider, so nothing changes for users.

* require Go 1.26.12 or later

  This Go version prefers P-384 to X25519 in TLS handshakes. If a server, proxy or firewall rejects the connection, set `GODEBUG=tlsdemote256ecc=0`.

## 0.1.0 (2026-12-03)

Initial public beta release.
