# Individual Contributor License Agreement ("Agreement") v2.2

Thank you for your interest in the Anthropic Terraform project (the "Project"), owned and managed by Anthropic, PBC (the "Company"). To clarify the intellectual property license granted with Contributions from any person or entity, the Company must have on file a signed Contributor License Agreement ("CLA") from each Contributor, indicating agreement with the license terms below. This Agreement is for Your protection as a Contributor as well as the protection of the Company and its users. It does not change Your rights to use Your own Contributions for any other purpose.

You accept and agree to the following terms and conditions for Your Contributions (present and future) that you submit to the Company. In return, the Company shall not use Your Contributions in a way that is contrary to the public benefit or inconsistent with its bylaws in effect at the time of the Contribution. Except for the license granted herein to the Company and recipients of software distributed by the Company, You reserve all right, title, and interest in and to Your Contributions.

## 1. Definitions

"You" (or "Your") shall mean the copyright owner or legal entity authorized by the copyright owner that is making this Agreement with the Company. For legal entities, the entity making a Contribution and all other entities that control, are controlled by, or are under common control with that entity are considered to be a single Contributor. For the purposes of this definition, "control" means (i) the power, direct or indirect, to cause the direction or management of such entity, whether by contract or otherwise, or (ii) ownership of fifty percent (50%) or more of the outstanding shares, or (iii) beneficial ownership of such entity.

"Contribution" shall mean any original work of authorship, including any modifications or additions to an existing work, that is intentionally submitted by You to the Company for inclusion in, or documentation of, any of the products owned or managed by the Company (the "Work"). For the purposes of this definition, "submitted" means any form of electronic, verbal, or written communication sent to the Company or its representatives, including but not limited to communication on electronic mailing lists, source code control systems, and issue tracking systems that are managed by, or on behalf of, the Company for the purpose of discussing and improving the Work, but excluding communication that is conspicuously marked or otherwise designated in writing by You as "Not a Contribution."

## 2. Grant of Copyright License

Subject to the terms and conditions of this Agreement, You hereby grant to the Company and to recipients of software distributed by the Company a perpetual, worldwide, non-exclusive, no-charge, royalty-free, irrevocable copyright license to reproduce, prepare derivative works of, publicly display, publicly perform, sublicense, and distribute Your Contributions and such derivative works.

## 3. Grant of Patent License

Subject to the terms and conditions of this Agreement, You hereby grant to the Company and to recipients of software distributed by the Company a perpetual, worldwide, non-exclusive, no-charge, royalty-free, irrevocable (except as stated in this section) patent license to make, have made, use, offer to sell, sell, import, and otherwise transfer the Work, where such license applies only to those patent claims licensable by You that are necessarily infringed by Your Contribution(s) alone or by combination of Your Contribution(s) with the Work to which such Contribution(s) was submitted. If any entity institutes patent litigation against You or any other entity (including a cross-claim or counterclaim in a lawsuit) alleging that Your Contribution, or the Work to which You have contributed, constitutes direct or contributory patent infringement, then any patent licenses granted to that entity under this Agreement for that Contribution or Work shall terminate as of the date such litigation is filed.

## 4. Legal Entitlement

You represent that you are legally entitled to grant the above license. If your employer(s) has rights to intellectual property that you create that includes your Contributions, you represent that you have received permission to make Contributions on behalf of that employer, that your employer has waived such rights for your Contributions to the Company, or that your employer has executed a separate Corporate CLA with the Company.

## 5. Original Creation

You represent that each of Your Contributions is Your original creation (see section 7 for submissions on behalf of others). You represent that Your Contribution submissions include complete details of any third-party license or other restriction (including, but not limited to, related patents and trademarks) of which you are personally aware and which are associated with any part of Your Contributions.

## 6. Support and Warranties

You are not expected to provide support for Your Contributions, except to the extent You desire to provide support. You may provide support for free, for a fee, or not at all. Unless required by applicable law or agreed to in writing, You provide Your Contributions on an "AS IS" BASIS, WITHOUT WARRANTIES OR CONDITIONS OF ANY KIND, either express or implied, including, without limitation, any warranties or conditions of TITLE, NON-INFRINGEMENT, MERCHANTABILITY, or FITNESS FOR A PARTICULAR PURPOSE.

## 7. Third-Party Work

Should You wish to submit work that is not Your original creation, You may submit it to the Company separately from any Contribution, identifying the complete details of its source and of any license or other restriction (including, but not limited to, related patents, trademarks, and license agreements) of which You are personally aware, and conspicuously marking the work as "Submitted on behalf of a third-party: [named here]".

## 8. Notification

You agree to notify the Company of any facts or circumstances of which You become aware that would make these representations inaccurate in any respect.
