# Contributing to the Anthropic Terraform Provider

Thank you for your interest in contributing. This document explains the process and what to expect.

## Contributor License Agreement

Before we can accept your contribution, you must sign our Contributor License Agreement.
The CLA bot will prompt you on your first pull request; sign by replying to the bot's comment.
This is a one-time requirement per contributor.

If you are contributing on behalf of an employer that may have rights in your contribution, that employer should sign our Corporate CLA.
Contact opensource-cla@anthropic.com to arrange this.

## Licensing

This project is licensed under the Apache License, Version 2.0 (see [LICENSE](LICENSE)), except for files whose header names another license.
[NOTICE](NOTICE) lists those files.

## Getting started

### Prerequisites

You need Go and the [Terraform CLI](https://developer.hashicorp.com/terraform/install).

You can [install Go manually](https://go.dev/doc/install); the minimum version is the `go` directive in `go.mod`.
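As a quick way to find that minimum, here is a small sketch that reads the directive. The `min_go_version` name is hypothetical and is not one of this repository's scripts.

```sh
# Hypothetical helper: print the version from the "go" directive of a go.mod
# file. Reads ./go.mod when no path is given.
min_go_version() {
  # Match the first line whose first field is exactly "go", then stop.
  awk '$1 == "go" { print $2; exit }' "${1:-go.mod}"
}
```

Run `min_go_version` from the repository root and compare the result with the output of `go version`.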

### Development setup

To set up the repository, run:

```sh
$ scripts/bootstrap
$ scripts/build-provider
```

These scripts install the required dependencies and build the provider binary into the repository root.

### Running tests

To execute the schema and unit tests, run:

```sh
$ scripts/test
```

By default, this does not run [acceptance tests](https://developer.hashicorp.com/terraform/plugin/framework/acctests),
because they interact with real cloud resources and can incur fees.

To run the acceptance tests, set the `TF_ACC` environment variable:

```sh
$ TF_ACC=1 scripts/test
```

### Running the provider locally

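To run a local build, point Terraform at the repository checkout with a `dev_overrides` block in your CLI configuration.
Terraform loads an overridden provider straight from that directory, so skip `terraform init` and run `terraform plan` or `terraform apply` directly.
If the configuration uses modules, run `terraform get` first.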

First, build the provider binary:

```sh
$ scripts/build-provider
```

Then edit (or create) `~/.terraformrc` so it contains the following, replacing the path with the location of your checkout:

```hcl
provider_installation {
  dev_overrides {
    "anthropics/anthropic" = "/local/path/to/this/repo"
  }
  direct {}
}
```
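If you would rather leave `~/.terraformrc` untouched, Terraform can read an alternate CLI configuration from the `TF_CLI_CONFIG_FILE` environment variable. The sketch below writes such a file plus a minimal configuration that references the provider. Both helper names and the `anthropic` local name are assumptions for illustration, and any provider settings or credentials are left out.

```sh
# Hypothetical helper: write a CLI config that overrides the provider.
# Usage: write_dev_tfrc <absolute path to checkout> <output file>
write_dev_tfrc() {
  cat > "$2" <<EOF
provider_installation {
  dev_overrides {
    "anthropics/anthropic" = "$1"
  }
  direct {}
}
EOF
}

# Hypothetical helper: write a minimal main.tf into the given directory.
# The source address must match the dev_overrides key.
# Assumption: "anthropic" as the provider's local name.
write_scratch_config() {
  mkdir -p "$1"
  cat > "$1/main.tf" <<'EOF'
terraform {
  required_providers {
    anthropic = {
      source = "anthropics/anthropic"
    }
  }
}
EOF
}
```

From the repository root, run `write_dev_tfrc "$PWD" /tmp/dev.tfrc` and `write_scratch_config /tmp/scratch`, then `TF_CLI_CONFIG_FILE=/tmp/dev.tfrc terraform -chdir=/tmp/scratch plan`. Terraform should warn that provider development overrides are in effect.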

## How to contribute

### Reporting issues

Open an issue on GitHub. When reporting a bug, include steps to reproduce, expected behavior, actual behavior, environment details, and relevant logs or error messages.
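One possible way to gather the environment details and logs is sketched below, using Terraform's `TF_LOG` and `TF_LOG_PATH` environment variables. The helper names are hypothetical.

```sh
# Hypothetical helper: print the OS, Go version, and Terraform version.
collect_env() {
  echo "OS: $(uname -sm)"
  go version
  terraform version
}

# Hypothetical helper: run a plan and write debug logs to the given file.
debug_plan() {
  TF_LOG=DEBUG TF_LOG_PATH="$1" terraform plan
}
```

Run `collect_env` and `debug_plan debug.log` from the directory that reproduces the bug. Debug logs can contain sensitive values, so review them before attaching them to a public issue.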

### Submitting pull requests

1. Fork the repository and create a branch from `main`.
2. Make your changes, following the code style guidelines below.
3. Add or update tests as appropriate.
4. Update documentation if your change affects public APIs or user-facing behavior.
5. Run the test suite and confirm all tests pass.
6. Open a pull request with a clear description of the change and its motivation.
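The command-line side of these steps can be sketched as follows. It assumes your fork is the `origin` remote, this repository is the `upstream` remote, and Git is version 2.23 or later (for `git switch`). The helper names are hypothetical.

```sh
# Hypothetical helper: create a branch from the latest upstream main.
# Assumption: "upstream" points at this repository.
start_branch() {
  git fetch upstream && git switch --no-track -c "$1" upstream/main
}

# Hypothetical helper: format, require no uncommitted changes to tracked
# files, run the tests, then push the current branch.
# Assumption: "origin" points at your fork.
push_branch() {
  scripts/format &&
    git diff --quiet HEAD &&
    scripts/test &&
    git push -u origin HEAD
}
```

Run `start_branch my-change`, commit your work, then run `push_branch` and open the pull request on GitHub. The `&&` chain stops before pushing if formatting changed a tracked file or a test failed.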

## Code style

This project uses the standard `gofmt` formatter. To format the code, run:

```sh
$ scripts/format
```
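To check formatting without rewriting files, `gofmt -l` lists the files whose formatting differs from `gofmt`'s. The `check_format` helper below is hypothetical and covers only `gofmt`, which may be less than `scripts/format` does.

```sh
# Hypothetical helper: fail if any Go file under the given path (default ".")
# is not gofmt-formatted. No files are modified.
check_format() {
  # A gofmt error, such as a syntax error, also counts as a failure.
  unformatted=$(gofmt -l "${1:-.}") || return 1
  if [ -n "$unformatted" ]; then
    printf 'Needs formatting:\n%s\n' "$unformatted" >&2
    return 1
  fi
}
```

The helper inspects the output because `gofmt -l` exits with status 0 even when it lists files.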

## Review process

All pull requests require review from at least one maintainer before merging.

## Questions

Open a discussion on GitHub.
