# Anthropic Terraform Provider

> [!NOTE]
> **Public beta.** This provider is beta pre-release software, provided under your agreement with Anthropic, such as the [Commercial Terms of Service](https://www.anthropic.com/legal/commercial-terms), and the Beta Services section of the [Service Specific Terms](https://www.anthropic.com/legal/service-specific-terms).
>
> As we continue development, there may be breaking changes that require updates to your configuration.
>
> **We'd love your feedback!** Please share any suggestions, bug reports, feature requests, or general thoughts by [filing an issue](https://github.com/anthropics/terraform-provider-anthropic/issues/new).

The Anthropic Terraform provider manages your Anthropic organization and your Claude Managed Agents resources as code.

## Documentation

Full documentation is available at **[platform.claude.com/docs/en/cli-sdks-libraries/sdks/terraform](https://platform.claude.com/docs/en/cli-sdks-libraries/sdks/terraform)**.
The [Terraform Registry](https://registry.terraform.io/providers/anthropics/anthropic/latest/docs) has a reference page for every resource and data source.

## Installation

`terraform init` installs the provider from the Terraform Registry for any configuration that uses `source = "anthropics/anthropic"`.

`anthropics/anthropic` is the only official source address for this provider.
A provider runs with access to your Anthropic credentials, so a provider installed from any other address could read them.
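
One way to confirm the source address is to inspect the dependency lock file that `terraform init` writes.
This is a minimal sketch, assuming the default `.terraform.lock.hcl` file and the public registry hostname `registry.terraform.io`; the helper name `check_anthropic_source` is hypothetical.

```shell
# Hypothetical helper: fails if the lock file records a provider named
# "anthropic" that comes from any address other than the official one.
check_anthropic_source() {
  # Assumption: the lock file has Terraform's default name and location.
  lock_file="${1:-.terraform.lock.hcl}"
  if [ ! -f "$lock_file" ]; then
    echo "missing $lock_file; run terraform init first" >&2
    return 1
  fi

  # Keep the "anthropic" provider entries, then drop the official address.
  # Assumption: the provider was resolved through registry.terraform.io.
  unexpected=$(grep -E '^provider ".*/anthropic"' "$lock_file" |
    grep -vF '"registry.terraform.io/anthropics/anthropic"' || true)

  if [ -n "$unexpected" ]; then
    echo "unexpected provider source: $unexpected" >&2
    return 1
  fi
}
```

For example, `terraform init && check_anthropic_source && terraform plan` stops before planning if the check fails.
The sketch only matches providers whose type name is exactly `anthropic`, so it does not replace reviewing the rest of the lock file.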

## Getting started

<!-- x-release-please-start-version -->

```hcl
terraform {
  required_providers {
    anthropic = {
      source  = "anthropics/anthropic"
      version = "~> 0.5.1"
    }
  }
}

provider "anthropic" {
  organization_id = "00000000-0000-0000-0000-000000000000" # From Organization settings in the Claude Console
}

resource "anthropic_workspace" "research" {
  name = "research"
}
```

<!-- x-release-please-end -->

Set up a credential in one of the following ways, then run `terraform init` and `terraform apply`:

- In a pipeline, use a [workload identity federation profile](https://platform.claude.com/docs/en/cli-sdks-libraries/sdks/terraform/authentication#run-terraform-from-a-pipeline) with the [`org:admin` scope](https://platform.claude.com/docs/en/cli-sdks-libraries/sdks/terraform/authentication#organization-credentials).
- At a terminal, run `ant auth login --profile admin --scope org:admin` with the [`ant` CLI](https://platform.claude.com/docs/en/cli-sdks-libraries/cli/quickstart), then `export ANTHROPIC_PROFILE=admin`.
- If neither option is available, set `ANTHROPIC_API_KEY` to an Admin API key.

When you use a profile, unset `ANTHROPIC_API_KEY` and `ANTHROPIC_AUTH_TOKEN`, because the provider uses either variable in preference to the profile.
For other credentials, see [Authenticate the Terraform provider](https://platform.claude.com/docs/en/cli-sdks-libraries/sdks/terraform/authentication).
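
The profile setup at a terminal can be sketched as a small shell function that clears the higher-priority variables and then selects the profile.
This is a minimal sketch, assuming a POSIX shell and a profile that already exists; the helper name `use_anthropic_profile` is hypothetical.

```shell
# Hypothetical helper: makes the current shell use the named profile.
# Assumption: the profile was already created, for example with `ant auth login`.
use_anthropic_profile() {
  # These variables take priority over a profile, so clear them first.
  unset ANTHROPIC_API_KEY ANTHROPIC_AUTH_TOKEN

  # Export the name so that child processes such as terraform inherit it.
  export ANTHROPIC_PROFILE="$1"
}
```

After `ant auth login --profile admin --scope org:admin`, you could run `use_anthropic_profile admin && terraform init && terraform apply`.
It is a function rather than a separate script because `unset` and `export` in a child process would not change your current shell.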

The [`examples`](examples) directory has complete configurations.

## Requirements

[Terraform](https://developer.hashicorp.com/terraform/install) 1.0 or later (1.11 or later to set write-only secrets).
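
A pipeline can check these minimums before it runs Terraform.
This is a minimal sketch, assuming dotted `major.minor.patch` version strings; the helper name `version_at_least` is hypothetical.

```shell
# Hypothetical helper: succeeds if version $1 is at least version $2.
# Assumption: versions are dotted numbers; missing fields count as zero.
version_at_least() {
  awk -v have="$1" -v want="$2" 'BEGIN {
    split(have, h, ".")
    split(want, w, ".")
    # Compare field by field as numbers, so that 1.9 sorts before 1.11.
    for (i = 1; i <= 3; i++) {
      if (h[i] + 0 > w[i] + 0) exit 0
      if (h[i] + 0 < w[i] + 0) exit 1
    }
    exit 0
  }'
}
```

Assuming the first line of `terraform version` has the form `Terraform vX.Y.Z`, you could call it as `version_at_least "$(terraform version | sed -n '1s/^Terraform v//p')" 1.11`.
Terraform's `required_version` setting in the `terraform` block enforces the same kind of minimum from within the configuration.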

## Contributing

This provider is maintained by Anthropic.
See [CONTRIBUTING.md](./CONTRIBUTING.md).

## License

This project is licensed under the Apache License, Version 2.0 (see [LICENSE](LICENSE)), except for files whose header names another license.
Files with HashiCorp's copyright header are licensed under the Mozilla Public License 2.0.
Files with the Go Authors' copyright notice contain code adapted from the Go standard library, which is under a BSD 3-Clause license.
