# Review instructions

Compatibility is the thing this repository can least afford to get wrong:
people apply configurations and state they wrote months ago, unattended, gated
on `terraform plan -detailed-exitcode`. So every pull request is reviewed for
breaking changes first and everything else second.
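
With `-detailed-exitcode`, `terraform plan` exits 0 for an empty plan, 1 for an
error and 2 for a plan with changes. A minimal sketch of such a gate, where the
`gate` helper and its labels are hypothetical:

```go
package main

import "fmt"

// gate is a hypothetical pipeline step that interprets the exit code of
// `terraform plan -detailed-exitcode`.
func gate(exitCode int) (string, error) {
	switch exitCode {
	case 0:
		return "clean", nil // empty plan
	case 2:
		return "changes", nil // the plan succeeded and has a diff
	default:
		return "", fmt.Errorf("plan failed with exit code %d", exitCode)
	}
}

func main() {
	for _, code := range []int{0, 1, 2} {
		result, err := gate(code)
		fmt.Println(code, result, err)
	}
}
```

A provider upgrade that turns a 0 into a 1 or a 2 for an unchanged
configuration changes what that pipeline does with nobody watching.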

## The rule

Treat the base branch as released. A provider has three things to stay
compatible with: the configurations people wrote, the state Terraform recorded
for them under the old provider, and what an apply did. A breaking change is
anything that makes one of those work worse with a provider built from the head
than with one built from the base. Report each one as a blocking finding at the
highest severity you have (Important, fix before merge), never as a nit, one
finding per break, whatever the version number says and however intentional
the change looks. A `!` in the title or a `BREAKING CHANGE:` note does not
lower that: a declared break costs Terraform users just as much, so it gets the
same finding, with the compatible alternative spelled out. Shipping one anyway
is the maintainers' call; review makes sure it is never the easy path. The
only exceptions are the [two allowed cases](#two-allowed-cases) below.

## What counts

Examples, not a closed list: if an existing user is worse off, it counts.

- **The configuration is no longer valid.** A resource type, data source,
  argument or attribute removed or renamed rather than deprecated; optional
  made required, or a required one added; a type or shape changed (string to
  number, list to set, one object to a list, attribute `x = {}` to block
  `x {}`); validation narrowed (a value dropped from an enum, matching made
  case-sensitive, a new length, range, pattern or cross-attribute rule,
  `ValidateConfig` or `ModifyPlan` rejecting a value); a value newly required
  to be known at plan time; a referenced computed or data source attribute
  removed, retyped or made unreadable; an attribute made sensitive (outputs
  that expose it without `sensitive = true` fail; mild, but say so).
- **The same configuration plans differently.** Replacement forced
  (`RequiresReplace` added or its condition widened, `ModifyPlan` requiring
  it); an update, or a diff that never converges (a default added, changed or
  removed, `Computed` dropped, normalization changed); `Read` turning the same
  API response into different state.
- **Existing state no longer reads, or reads as something else.** Terraform
  keeps every value the old provider returned in the state file and hands it
  to the new provider on the next plan, decoded against the new schema. An
  attribute retyped or reshaped without a schema `Version` bump and a
  `StateUpgrader` can fail that decode for every existing resource, or decode
  into something else; a `Version` raised without an upgrader from every
  earlier version fails it outright; an upgrader that drops or reinterprets a
  value corrupts state quietly. A changed `id` format makes `Read` miss the
  resource, so it falls out of state and is created a second time; a changed
  import ID format breaks `import` blocks and runbooks. Root outputs, and the
  `terraform_remote_state` consumers behind them, read these stored values too,
  so a renamed or retyped attribute breaks configurations that never mention
  the resource.
- **The same plan applies differently.** Nothing in CI sees this class; users
  meet it in production. A value sent to a different API field or endpoint, or
  a request body that changed shape; credential and endpoint resolution changed
  (the precedence among `api_key`, `auth_token`, `profile` and the
  `ANTHROPIC_*` variables, a variable no longer read, a check on which
  organization or workspace the credentials act in added or dropped, base URL
  handling); `Delete` no longer treating a 404 as done, or `Read` no longer
  dropping a resource that is gone.
- **Requirements rise.** A higher minimum Terraform version or plugin protocol
  (`terraform-registry-manifest.json`), a changed registry address, a platform
  dropped from the release build, a dependency bump that changes behaviour on
  the wire.
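
The state class is easy to miss because the new schema looks fine on its own.
A minimal sketch of one object reshaped into a list with no upgrader, using
`encoding/json` as a stand-in for the provider's real state decoding; the
`limits` and `rpm` attributes are hypothetical:

```go
package main

import (
	"encoding/json"
	"fmt"
)

// All names here are hypothetical, and encoding/json only stands in for
// decoding stored state against a schema.
type limit struct {
	RPM int `json:"rpm"`
}

// baseState is the shape the base wrote: one object.
type baseState struct {
	Limits limit `json:"limits"`
}

// headState is the shape the head expects: a list of objects.
type headState struct {
	Limits []limit `json:"limits"`
}

// stored is what an existing user has in the state file.
const stored = `{"limits":{"rpm":60}}`

func decode(raw string, into any) error {
	if err := json.Unmarshal([]byte(raw), into); err != nil {
		return fmt.Errorf("decoding state: %w", err)
	}
	return nil
}

func main() {
	fmt.Println("base:", decode(stored, &baseState{})) // succeeds
	fmt.Println("head:", decode(stored, &headState{})) // fails: object, not array
}
```

A test that only creates new resources under the head never runs the second
decode.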

Not breaking: additions (a resource, data source, optional argument, computed
attribute, accepted value), widened validation, required made optional,
replacement relaxed to an update, a deprecation that keeps the behaviour,
behaviour reachable only through something new, a fix for what failed for
everyone (one that only moves the error earlier is the first allowed case
below), and changes confined to `docs/` (rendered from the schema
descriptions by `scripts/generate-docs`), `examples/`, tests, CI, `tools/`,
`scripts/`, message wording or debug logs. Mild cases get a nit rather than
silence: a new default that makes every resource plan one update, or
`UseStateForUnknown` dropped from a computed attribute.
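
For an enum, the difference between widened and narrowed validation is whether
every value the base accepted is still accepted. A minimal sketch of that
check, with a hypothetical `verdict` helper and made-up values:

```go
package main

import "fmt"

// verdict is a hypothetical helper comparing the values an enum accepts on
// the base and on the head. Only values the head lost matter.
func verdict(base, head []string) string {
	accepted := make(map[string]bool, len(head))
	for _, v := range head {
		accepted[v] = true
	}
	var lost []string
	for _, v := range base {
		if !accepted[v] {
			lost = append(lost, v)
		}
	}
	if len(lost) > 0 {
		return fmt.Sprintf("narrowed: %v no longer accepted", lost)
	}
	return "not breaking"
}

func main() {
	base := []string{"low", "high"}
	fmt.Println(verdict(base, []string{"low", "medium", "high"})) // not breaking
	fmt.Println(verdict(base, []string{"low", "medium", "max"}))  // narrowed: [high] no longer accepted
}
```

The second list is longer than the base's and still breaks, because an added
value does not make up for a dropped one.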

## Two allowed cases

Two kinds of change match the list above and are still not blocking. Each has
conditions, and the pull request has to show that they hold. Where a condition
is not met or not shown, the change is a break like any other, and so is any
part of it that goes further than its case covers.

**An error moved from apply to plan.** A new plan-time error (a validator,
`ValidateConfig`, `ModifyPlan`) is allowed when every plan it rejects is one
whose apply already fails on the base. Nobody had that configuration working;
they now hear about it earlier. A `terraform plan` gate that passed now fails,
and the error holds up the rest of the workspace until the configuration is
fixed; that cost is accepted, because the apply behind it never succeeded.
Check that:

- The apply fails for everyone. A limit that differs by organization, platform
  or enabled feature does not qualify.
- The pull request shows the failure on the base: the configuration and the
  API's error, or a test that pins it.
- The error is raised only on a plan that would send the failing request.
  Terraform also validates the configuration of an imported resource whose
  block leaves the argument or nested block out, and it validates under
  `plan -generate-config-out` and `plan -destroy`; a value can also be unknown
  at plan time. All of those must go on working as they do on the base, which
  can mean raising the error from `ModifyPlan`, where the planned action is
  known, rather than from a validator.
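
The last condition can be sketched as a check that looks at the planned action
first. This assumes a hypothetical `owner` argument that the API requires on
create and nowhere else; the types are simplified stand-ins, not the plugin
framework's:

```go
package main

import "fmt"

// action and value are hypothetical, simplified stand-ins.
type action int

const (
	create action = iota // includes the create half of a replacement
	update
	noOp
	destroy
)

type value struct {
	known bool // false while the value depends on something not yet applied
	null  bool
}

// checkPlan rejects only the plan assumed to fail at apply on the base:
// a create whose owner is known to be null.
func checkPlan(a action, owner value) error {
	if a != create || !owner.known {
		return nil // imports, updates, destroys and unknowns go through
	}
	if owner.null {
		return fmt.Errorf("owner is required to create this resource")
	}
	return nil
}

func main() {
	omitted := value{known: true, null: true}
	for _, a := range []action{create, update, noOp, destroy} {
		fmt.Println(a, checkPlan(a, omitted))
	}
}
```

A validator sees only the configuration, so the same rule written there would
also reject the imported resource and the destroy.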

**A break that comes with a state migration.** A resource type may be renamed,
or one of its attributes may change type, shape or name, when the same pull
request migrates existing state, so that a resource created under the base
still plans, applies and destroys under the head: a schema `Version` bump and a
`StateUpgrader` for a changed attribute, `MoveState` for a renamed resource
type. Data sources and the provider block have no state to migrate, so this
case never covers them. Users may still have to edit their configuration, and
every `Version` bump has two side effects: `terraform state show` fails until
the first apply, and an older provider cannot read state the new one has
written. All of that is allowed too. Review the migration rather than blocking
the change. Check that:

- There is an upgrader from every earlier `Version`, not only the latest.
- Every stored value arrives with the same meaning; none is dropped or
  reinterpreted.
- A checked-in test runs the migration on state as the base writes it, and the
  pull request shows, by a test or by Terraform runs it describes, that such
  state reaches an empty plan once the configuration is updated and can still
  be destroyed.
- The pull request says what is left for the user to do, such as the edit to
  their configuration or a `moved` block, in words that can go in the release
  notes.

This covers the migrated type or attribute and the configuration edit that goes
with it, and nothing else in the pull request. No migration helps with narrowed
validation, a forced replacement or a different request at apply, so those stay
blocking.
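
A minimal sketch of the first two migration checks, with one upgrader per
earlier version, each going straight to the current shape. The `timeout`
attribute and its history are hypothetical, and plain functions stand in for
`StateUpgrader`:

```go
package main

import (
	"encoding/json"
	"fmt"
	"strconv"
)

// Hypothetical history: version 0 stored timeout as a string of seconds,
// version 1 as a number, and version 2 renames it to timeout_seconds.
const currentVersion int64 = 2

type current struct {
	TimeoutSeconds *int64 // nil stands for a null value
}

var upgraders = map[int64]func(raw []byte) (current, error){
	0: func(raw []byte) (current, error) {
		var old struct {
			Timeout *string `json:"timeout"`
		}
		if err := json.Unmarshal(raw, &old); err != nil || old.Timeout == nil {
			return current{}, err // null stays null instead of becoming 0
		}
		n, err := strconv.ParseInt(*old.Timeout, 10, 64)
		if err != nil {
			return current{}, fmt.Errorf("upgrading timeout: %w", err)
		}
		return current{TimeoutSeconds: &n}, nil
	},
	1: func(raw []byte) (current, error) {
		var old struct {
			Timeout *int64 `json:"timeout"`
		}
		if err := json.Unmarshal(raw, &old); err != nil {
			return current{}, err
		}
		return current{TimeoutSeconds: old.Timeout}, nil
	},
}

// missing lists the earlier versions that have no upgrader.
func missing() []int64 {
	var gaps []int64
	for v := int64(0); v < currentVersion; v++ {
		if upgraders[v] == nil {
			gaps = append(gaps, v)
		}
	}
	return gaps
}

func main() {
	fmt.Println("versions without an upgrader:", missing())
}
```

The unit stays seconds in every version; an upgrader that copied the number
into a field read as milliseconds would decode cleanly and still reinterpret
the value.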

## Secrets

A credential must not reach the state file or a saved plan. `Sensitive` alone
only hides a value in plan output: Terraform still stores it. So hand-written
code that adds an attribute carrying a credential must make it write-only: a
`<name>_wo` attribute with `WriteOnly` set, and a `<name>_wo_version` sibling
that says when to send it again. Report a stored credential as a blocking
finding, Important like a breaking change, unless the pull request says why it
cannot be write-only. A finding here names this section instead of a break
class and needs no `tools/tfcompat` case.
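
Since the credential is never stored, there is nothing to diff it against, and
the version sibling is what triggers a resend. A minimal sketch of that logic,
assuming a hypothetical `token` credential and simplified types in place of
the plugin framework's:

```go
package main

import "fmt"

// config is a hypothetical configuration with token_wo and token_wo_version.
type config struct {
	TokenWO        string
	TokenWOVersion int64
}

// state keeps the version only; it has no field that could hold the token.
type state struct {
	TokenWOVersion int64
}

// apply builds the request body and the next state. prior is nil on create.
func apply(prior *state, cfg config) (map[string]string, state, error) {
	body := map[string]string{}
	next := state{TokenWOVersion: cfg.TokenWOVersion}
	if prior != nil && prior.TokenWOVersion == cfg.TokenWOVersion {
		return body, next, nil // same version: do not send the token again
	}
	if cfg.TokenWO == "" {
		return nil, state{}, fmt.Errorf("token_wo is empty at version %d", cfg.TokenWOVersion)
	}
	body["token"] = cfg.TokenWO
	return body, next, nil
}

func main() {
	body, next, err := apply(&state{TokenWOVersion: 1}, config{"rotated", 2})
	_, sent := body["token"]
	fmt.Println(sent, next.TokenWOVersion, err) // true 2 <nil>
}
```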

## Where to look

CI's `breaking-changes` job (`tools/tfcompat`; see `tools/README.md`) has
Terraform validate, plan and plan to destroy the same configurations and state
under the base and the head, and fails on anything the head treats worse.
Report a break even when the job should catch it too, and spend most of your
effort where it is blind: everything that happens while talking to the API
(`Configure`, `Create`, `Read`, `Update`, `Delete`, `ImportState`; read the
models' `json` tags and marshalling, not only the schema), value rules whose
limits never show in an error message (regular expressions, custom validators,
semantic equality), `RequiresReplaceIf` and `ModifyPlan` conditions that depend
on particular values or on one field changing alone, the contents of files the
provider reads, state upgraders, import parsing, sensitivity, and version
gates.
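
The `json` tags deserve the attention because a one-word edit can change the
request while the schema and the plan stay identical. A minimal sketch with a
hypothetical request model, where the head only adds `omitempty`:

```go
package main

import (
	"encoding/json"
	"fmt"
)

// baseBody and headBody are hypothetical request models.
type baseBody struct {
	Name        string `json:"name"`
	Description string `json:"description"`
}

type headBody struct {
	Name        string `json:"name"`
	Description string `json:"description,omitempty"`
}

// wire returns the request body as the API would receive it.
func wire(v any) (string, error) {
	b, err := json.Marshal(v)
	if err != nil {
		return "", fmt.Errorf("marshalling request: %w", err)
	}
	return string(b), nil
}

func main() {
	// The user clears the description.
	fmt.Println(wire(baseBody{Name: "a"})) // {"name":"a","description":""} <nil>
	fmt.Println(wire(headBody{Name: "a"})) // {"name":"a"} <nil>
}
```

If the API treats a missing field as "leave unchanged" (an assumption to check
per endpoint), the head can no longer clear the description.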

The job knows nothing of the two allowed cases and has no allowlist, so it is
often red on them. Read its findings rather than taking a red run to mean a
break, or a green one to mean the conditions hold. It never applies, so it
cannot tell that the base's apply failed, and it reports a moved error as
`rejected`. It plans the base's state under the head, so a missing upgrader
shows as `rejected` at the `live` stage, with an error about reading or
upgrading state; but it also gives the head the base's configurations, so a
changed type, shape or name is reported however good the migration is. Match
every finding to the declared change by resource type and path, and report any
that is left over. The evidence that a migration works is what the pull request
shows, not this job.
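
The matching step can be sketched as a filter. The `finding` type, the resource
names and the paths are hypothetical rather than the job's real output:

```go
package main

import (
	"fmt"
)

// finding is a hypothetical record, not the tools/tfcompat output format.
type finding struct {
	Type, Path string
}

func (f finding) String() string { return fmt.Sprintf("%s.%s", f.Type, f.Path) }

// leftover returns the findings that no declared change accounts for.
func leftover(found, declared []finding) []finding {
	var rest []finding
	for _, f := range found {
		covered := false
		for _, d := range declared {
			if f.Type == d.Type && f.Path == d.Path {
				covered = true
				break
			}
		}
		if !covered {
			rest = append(rest, f)
		}
	}
	return rest
}

func main() {
	declared := []finding{{"example_widget", "limits"}}
	found := []finding{
		{"example_widget", "limits"},
		{"example_widget", "limits_mode"},
	}
	fmt.Println(leftover(found, declared)) // [example_widget.limits_mode]
}
```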

## What to write

Name the resource type and attribute path, the class above, and what an
existing user sees in Terraform's terms: the validate or plan error, the state
decode error, `# forces replacement`, a plan that is never clean, or a silent
change at apply. When the break is not obvious, add the smallest configuration
written against the base that shows it. Add the compatible alternative when
there is one: deprecate first,
accept both spellings for a release, add a state upgrader, narrow the
condition, keep the old default.
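
As one example of such an alternative, a minimal sketch of accepting both
spellings, assuming a hypothetical rename of `label` to `display_name` and
using pointers for arguments that may be unset:

```go
package main

import "fmt"

// resolve picks the value from the hypothetical label (old) or display_name
// (new) argument. The old spelling keeps working and earns a warning.
func resolve(label, displayName *string) (value, warning string, err error) {
	switch {
	case label != nil && displayName != nil:
		return "", "", fmt.Errorf("set label or display_name, not both")
	case label != nil:
		return *label, "label is deprecated; use display_name", nil
	case displayName != nil:
		return *displayName, "", nil
	default:
		return "", "", nil // both optional, as label is assumed to be on the base
	}
}

func main() {
	name := "prod"
	fmt.Println(resolve(&name, nil))
	fmt.Println(resolve(nil, &name))
}
```

The only new error needs `display_name` to be set, which no configuration
written against the base can do.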

Then say whether the `breaking-changes` job caught it. If it did not, the fix
is not complete until `tools/tfcompat` catches it too: ask for the check to be
added there, with a row in its mutation table (`tfcompattest/toy_test.go`)
showing the class is now caught, in the same pull request or a follow-up.
Where the job cannot see the class at all, because it happens while talking
to the API, ask for a provider test instead. A break that review finds and
the tooling never learns is one a user finds next time.
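
Such a provider test can stub the HTTP transport and pin the behaviour against
a canned response. A minimal sketch for `Delete` treating a 404 as done, where
`deleteResource`, `stub` and the URL are hypothetical and not this provider's
client:

```go
package main

import (
	"fmt"
	"net/http"
)

// roundTripFunc lets a function act as an http.RoundTripper.
type roundTripFunc func(*http.Request) (*http.Response, error)

func (f roundTripFunc) RoundTrip(r *http.Request) (*http.Response, error) { return f(r) }

// stub is a hypothetical helper: a client that answers every request with
// the given status and never touches the network.
func stub(status int) *http.Client {
	return &http.Client{Transport: roundTripFunc(func(r *http.Request) (*http.Response, error) {
		return &http.Response{StatusCode: status, Header: http.Header{}, Body: http.NoBody, Request: r}, nil
	})}
}

// deleteResource is a hypothetical stand-in for the API call behind Delete.
func deleteResource(c *http.Client, url string) error {
	req, err := http.NewRequest(http.MethodDelete, url, nil)
	if err != nil {
		return err
	}
	resp, err := c.Do(req)
	if err != nil {
		return err
	}
	defer resp.Body.Close()
	// A resource that is already gone counts as deleted.
	if resp.StatusCode == http.StatusNotFound || resp.StatusCode/100 == 2 {
		return nil
	}
	return fmt.Errorf("delete failed with status %d", resp.StatusCode)
}

func main() {
	const url = "https://api.example.com/widgets/1" // placeholder
	for _, status := range []int{204, 404, 500} {
		fmt.Println(status, deleteResource(stub(status), url))
	}
}
```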

For an allowed case, file no finding for the change itself. Leave a note that
does not block, saying which case it is, what the pull request shows for each
condition, and which of the job's findings it accounts for. A condition that is
not met or not shown gets the usual blocking finding, naming the condition.
Neither case needs a new `tools/tfcompat` row.
